6 min read

Step 2: Launch a pilot

Good pilots deliver quick wins while building capability. Choose projects carefully, show cross-functional potential, and learn rigorously from every experiment.

Choose your pilot projects

AI adoption in life sciences starts with pilots aligned to both business objectives and scientific priorities. The goal is to find where AI delivers the most value while keeping risk to patient safety and compliance low.
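
One way to make that trade-off explicit is to screen candidates on risk first and rank only the survivors by value. The following is a minimal sketch, assuming a hypothetical 1-to-5 scoring scale and a hypothetical risk ceiling of 2. The Candidate type, the shortlist function, and the pilot names and scores are illustrative placeholders, not a prescribed method.

```python
from dataclasses import dataclass


@dataclass(frozen=True)
class Candidate:
    """Hypothetical pilot candidate, scored 1 (low) to 5 (high)."""
    name: str
    value: int
    safety_risk: int
    compliance_risk: int


def shortlist(candidates, max_risk=2):
    """Drop candidates above the risk ceiling, then rank the rest by value."""
    # The worse of the two risk scores decides eligibility.
    # Assumption: a ceiling of 2 counts as "low risk".
    eligible = [
        c for c in candidates
        if max(c.safety_risk, c.compliance_risk) <= max_risk
    ]
    return sorted(eligible, key=lambda c: c.value, reverse=True)


# Placeholder names and scores, for illustration only.
candidates = [
    Candidate("Pilot A", value=4, safety_risk=1, compliance_risk=2),
    Candidate("Pilot B", value=5, safety_risk=4, compliance_risk=3),
    Candidate("Pilot C", value=3, safety_risk=1, compliance_risk=1),
]

print([c.name for c in shortlist(candidates)])  # ['Pilot A', 'Pilot C']
```

Treating risk as a gate rather than a weighted term means a high value score cannot offset a patient-safety or compliance concern: Pilot B scores highest on value but never makes the list.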

Unlike industries where "move fast and break things" is acceptable, life sciences demands a measured approach. Starting with lower-risk, high-value applications builds capability and trust before teams tackle more complex scientific decision support. Here are three strong first projects.

1. Scientific documentation and regulatory report generation

Tools that turn research data, study protocols, and clinical findings into structured documents, from regulatory submissions to research reports, are an ideal first investment. Scientific writing is low-hanging fruit: AI assistance accelerates existing workflows without altering scientific judgment, and a small team can get started. Done well, it reduces researcher burnout, returns time to actual science, and shows quick ROI.

2. Research synthesis and literature review

Scientific knowledge doubles every few years, and staying current across hundreds of papers by hand is impossible. Claude synthesizes findings across large bodies of literature, drawing on PubMed, bioRxiv, and proprietary databases, and delivers cited, structured insights tied to a specific research question. The work stays assistive and fully reviewable, which keeps risk low.

3. Clinical trial protocol analysis

Reviewing trial protocols against regulatory guidance, eligibility criteria, and endpoint definitions can take weeks and require several specialist reviewers. Claude ingests full protocols, cross-references them against guidance, flags inconsistencies, and produces structured summaries that cite the relevant protocol sections for reviewer validation. Because a human validates every finding, protocol analysis is a low-risk way to move faster.
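
The cite-then-validate pattern behind literature review and protocol analysis can be sketched in a few lines. This minimal example assumes each AI-generated finding arrives with a section ID and a verbatim quote; it checks that the quote really appears in the cited section and accepts nothing until a reviewer signs off. The Finding fields, the triage function, the bucket names, and the sample protocol text are all hypothetical and do not reflect any Claude output format.

```python
from dataclasses import dataclass
from typing import Optional


@dataclass
class Finding:
    """Hypothetical shape for one AI-generated finding."""
    claim: str
    section_id: str
    quote: str
    approved_by: Optional[str] = None  # set only by a human reviewer


def normalize(text):
    """Collapse whitespace and lowercase so formatting does not break matches."""
    return " ".join(text.split()).lower()


def citation_resolves(finding, sections):
    """True if the cited section exists and contains the quoted text."""
    source = sections.get(finding.section_id)
    if source is None or not finding.quote.strip():
        return False
    return normalize(finding.quote) in normalize(source)


def triage(findings, sections):
    """Sort findings so only cited, human-approved ones are accepted."""
    buckets = {"unverified": [], "needs_review": [], "accepted": []}
    for finding in findings:
        if not citation_resolves(finding, sections):
            buckets["unverified"].append(finding)
        elif finding.approved_by is None:
            buckets["needs_review"].append(finding)
        else:
            buckets["accepted"].append(finding)
    return buckets


# Invented protocol text and findings, for illustration only.
sections = {
    "5.1": "Participants must be aged 18 to 65.",
    "5.2": "Exclude participants older than 70.",
}
findings = [
    Finding("Upper age limit differs from 5.1", "5.2", "older than 70"),
    Finding("Upper age limit is 65", "5.1", "aged 18 to 65", "reviewer_1"),
    Finding("Endpoint is undefined", "9.9", "primary endpoint"),
]

result = triage(findings, sections)
print({name: len(items) for name, items in result.items()})
# {'unverified': 1, 'needs_review': 1, 'accepted': 1}
```

The automated check confirms only that a citation points at real text, not that the claim is correct. That judgment stays with the reviewer.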

Showcase cross-functional potential

Successful pilots create momentum, but momentum alone won't scale adoption. Design pilots that reveal possibilities beyond their immediate scope. When research sees success with literature synthesis, clinical teams start imagining documentation applications. When drug safety demonstrates adverse-event pattern detection, regulatory affairs envisions faster submission preparation. This cross-pollination drives organic expansion beyond the initial plan.

To promote AI adoption and foster knowledge-sharing, create structured opportunities for cross-functional learning, such as a monthly AI showcase where pilot teams present their work. These sessions should include live demonstrations within scientific or regulatory workflows, before-and-after comparisons of documentation time or analysis speed, and open discussion of the validation approaches and safety considerations discovered along the way.

Align on clear success metrics

Before launching any pilot, set concrete success metrics that stakeholders understand and accept. They typically span five dimensions:

  • Adoption metrics track how many people use the tools and how often, including daily active users, feature use, and session frequency across teams
  • Efficiency measures document time saved and productivity gains, such as cutting report preparation from weeks to hours
  • Quality metrics confirm that outputs meet your standards, using measures such as data-extraction accuracy, error rates, and first-pass approval rates
  • Scientific and regulatory impact metrics track downstream outcomes, such as faster discovery timelines, improved trial recruitment and retention, earlier safety-signal detection, and higher-quality submissions
  • Satisfaction scores capture the user experience through Net Promoter Scores, task difficulty ratings, and willingness to recommend the tool

Track these weekly to catch issues early, review monthly to spot trends, and adjust based on data rather than assumptions. This builds accountability and confidence in your AI program.
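
A weekly check might look like the sketch below, which computes one metric each for adoption, efficiency, quality, and satisfaction and flags any that fall short of an agreed target. The Net Promoter Score follows the standard definition (the percentage of 9 and 10 ratings minus the percentage of 0 to 6 ratings). The function names, input figures, and targets are assumptions for illustration, not benchmarks.

```python
def nps(scores):
    """Net Promoter Score from 0-10 ratings, on a -100 to 100 scale."""
    promoters = sum(1 for s in scores if s >= 9)
    detractors = sum(1 for s in scores if s <= 6)
    return 100 * (promoters - detractors) / len(scores)


def weekly_snapshot(active, licensed, baseline_hours, pilot_hours,
                    approved_first_pass, submitted, ratings):
    """Hypothetical helper: one metric per measurable dimension."""
    return {
        "adoption": active / licensed,
        "time_saved": (baseline_hours - pilot_hours) / baseline_hours,
        "first_pass": approved_first_pass / submitted,
        "nps": nps(ratings),
    }


def below_target(snapshot, targets):
    """Names of metrics that miss their target (higher is better for all four)."""
    return [name for name, goal in targets.items() if snapshot[name] < goal]


# Placeholder inputs and targets, not real pilot data.
snapshot = weekly_snapshot(
    active=18, licensed=24,
    baseline_hours=40, pilot_hours=6,
    approved_first_pass=7, submitted=10,
    ratings=[10, 9, 8, 6, 10],
)
targets = {"adoption": 0.6, "time_saved": 0.5, "first_pass": 0.8, "nps": 30}

print(below_target(snapshot, targets))  # ['first_pass']
```

Scientific and regulatory impact is left out because outcomes such as discovery timelines tend to move too slowly for a weekly view and fit better in the monthly review.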

Conduct pilot post-mortems

Once a pilot concludes, the real learning begins. Look past the headline numbers to the story behind them: the moments when users found unexpected value, the friction that emerged in practice, and the workarounds teams invented when the tool didn't quite fit their workflow. These anecdotes are often more informative than the metrics.

On the technical side, probe system reliability, integration snags, data-quality surprises, and infrastructure needs that surfaced only under real conditions. On the human side, understanding adoption takes detective work: why did some teams embrace the tool while others quietly resisted, and what practical barriers got in the way?