Step 3: Scale impact

Moving from successful pilots to organization-wide adoption takes structured training that builds real capability, centers of excellence that include scientific domain experts, and governance that scales with adoption while protecting patient safety and compliance.

Turn pilots into a launchpad for AI upskilling

Scaling a pilot's success requires deep AI capability in every role, from the C-suite to your bench scientists. Treat training not as a set of compliance modules but as an investment in your people's ability to deliver better science with less administrative drag.

Don't overlook experiential learning. Hackathons bring energy and experimentation that top-down training never achieves. When teams compete to solve real problems with AI, learning happens organically and enthusiasm builds.

Consider peer learning and mentorship programs that pair experienced users with colleagues who are just starting out, built around regular check-ins, shadowing in real workflows, and problem-solving sessions. You can also create certification programs that validate competency through real-world assessments rather than multiple-choice tests.

Establish centers of excellence

Create specialized teams, or centers of excellence, dedicated to sustaining and expanding AI capability. These teams develop best practices that apply across functions, provide technical support and troubleshooting, and systematically test new use cases.

Structure them with clear accountability and cross-functional representation that prevents siloed thinking. Include technical architects who understand integration and data flows, domain experts from each major function who translate scientific needs into AI opportunities, and data scientists who tune performance and spot emerging capabilities.