The AI imperative for life sciences

Life sciences organizations are putting frontier AI into the hands of their scientists and regulatory teams, and the early movers are seeing real gains in how quickly they can work.

The appetite is there. Deloitte's 2026 State of AI in the Life Sciences and Healthcare Industry report found that 72 percent of healthcare and life sciences companies plan to deploy agentic AI in the next two years. But only 34 percent feel highly prepared to adopt it, and just 28 percent feel ready to handle the risk and governance that come with it.

That gap between ambition and readiness is no surprise. The stakes are higher in life sciences than almost anywhere else: patient safety and scientific integrity depend on getting it right. Data is fragmented across discovery, development, and regulatory functions. Frameworks like GxP, 21 CFR Part 11, FDA guidance, and the EU AI Act demand strict compliance, and scientists rightly question whether AI can meet the rigor their work requires.

Working alongside our customers, Anthropic has developed a proven, three-step approach to bringing AI to life sciences organizations, one built for the realities of regulated science:

  • Lay the foundation. Organizations begin by building a solid base: strategy, stakeholder alignment, and governance.
  • Launch a pilot. Next, teams run carefully chosen pilots that show value quickly while building real expertise.
  • Scale impact. Finally, successful pilots expand across the business through structured rollout programs and centers of excellence.

This guide covers what matters at each step. We'll start by identifying high-impact use cases across R&D, clinical development, regulatory affairs, and commercial functions. We'll then walk through how to build business cases that win cross-functional support while meeting compliance requirements. And we'll share how teams at Bluenote, Biomni, FutureHouse, and Novo Nordisk put AI to work to drive better scientific and regulatory outcomes.

Let's dive in.