The vision: AI-first enterprises that reshape life sciences
2 min readSix months from now, your organization could look different. Research teams compress discovery timelines by months as AI agents synthesize decades of literature and surface novel targets. Regulatory teams prepare submissions in weeks instead of quarters, with assistants that understand CFR, ICH guidelines, and global requirements. Clinical operations resolve protocol questions and safety signals in near real time.
The deeper change goes beyond efficiency. AI-first life sciences organizations bring therapies to patients faster, catch safety signals earlier, and draw out insight buried in decades of clinical and real-world data. They free every scientist to focus on discovery and every regulatory team to build stronger submissions.
The question isn't whether AI will reshape life sciences. It's whether your organization will lead that change or follow competitors who moved first.
Ready to begin your AI transformation?
Join organizations already putting Claude to work.
- Contact Anthropic's Sales team to discuss your use cases and implementation strategy
- Learn about Claude for Life Sciences, trusted by organizations like Eli Lilly, AbbVie, and Sanofi to accelerate scientific discovery
- Access Claude through Claude for Microsoft 365, Claude Cowork, and Claude Code
- Review our enterprise documentation and safety guidelines at docs.anthropic.com and the Trust Center
- Explore Claude Code to accelerate scientific and regulatory engineering workflows