Your AI transformation starts today
Successful adoption begins with an honest assessment of where you stand and a clear view of the path forward.
Life Sciences AI Adoption Index
Before your first pilots, rate your organization from 1 to 6 on each dimension below, then add up the scores to find your starting point.
| Dimension | Building foundation (1–2) | Growing capability (3–4) | Transformation ready (5–6) | Your score |
|---|---|---|---|---|
| Executive commitment | AI viewed as an IT or informatics project | C-suite interested, competing R&D priorities | CEO championing AI across drug development, multi-year commitment | |
| Data infrastructure | Siloed lab, clinical, and manufacturing systems; manual data entry | Centralized data warehouse, basic governance and lineage tracking | Modern platform, automated pipelines from bench to submission | |
| Technical capabilities | Legacy LIMS and ERP, limited cloud adoption | Hybrid cloud, basic DevOps, some API integrations | Cloud-native, strong engineering team, real-time data access | |
| Regulatory and compliance readiness | Reactive, manual controls; AI outputs not audit-ready | Established validation program, regular audits, basic 21 CFR Part 11 compliance | Proactive controls, automated audit trails, AI outputs validated for submission | |
| Change management | Initiatives stall due to scientific skepticism or IT friction | Mixed adoption; scientists using AI tools inconsistently | Proven change management, high trust among researchers and compliance teams | |
| Cross-functional collaboration | R&D, regulatory, and manufacturing operate in silos | Regular cross-functional meetings, shared goals emerging | Integrated teams across discovery, clinical, CMC, and regulatory affairs | |
| AI and ML maturity | No AI experience beyond exploratory tools | Initial models in production (e.g., predictive analytics, image analysis) | Multiple AI applications deployed across the development lifecycle | |
| Validated data and IP governance | No formal data governance for AI inputs | Data classification in progress, basic access controls | Validated data sources, clear IP ownership, audit-ready provenance | |
| Budget and resources | Project-based funding tied to individual studies | Annual AI budget established, dedicated informatics team | Multi-year investment secured, AI embedded in portfolio planning | |
Scoring guide
- 30 to 48 points (high readiness): Launch a comprehensive program with multiple pilots across functions.
- 16 to 29 points (moderate readiness): Begin with three to five strategic pilots while addressing foundational gaps.
- 8 to 15 points (building readiness): Secure executive sponsorship and establish governance before launching one or two narrow pilots.
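If several leaders fill in the index, a small script keeps the scoring consistent. This is a minimal sketch, assuming all nine dimensions carry equal weight and that the cut-offs at 16 and 30 are the only band boundaries. The function name `assess` and the sample scores are hypothetical.

```python
# Dimension names follow the index table; each is scored from 1 to 6.
DIMENSIONS = (
    "Executive commitment",
    "Data infrastructure",
    "Technical capabilities",
    "Regulatory and compliance readiness",
    "Change management",
    "Cross-functional collaboration",
    "AI and ML maturity",
    "Validated data and IP governance",
    "Budget and resources",
)


def assess(scores):
    """Hypothetical helper: return (total, readiness band, foundational gaps)."""
    for name in DIMENSIONS:
        # A missing dimension yields None, which also fails this check.
        if scores.get(name) not in range(1, 7):
            raise ValueError(f"{name} needs a whole score from 1 to 6")

    # Assumption: every dimension is weighted equally.
    total = sum(scores[name] for name in DIMENSIONS)
    if total >= 30:
        band = "high readiness"
    elif total >= 16:
        band = "moderate readiness"
    else:
        band = "building readiness"

    # Scores of 1 or 2 fall in the "Building foundation" column.
    gaps = [name for name in DIMENSIONS if scores[name] <= 2]
    return total, band, gaps


# Made-up scores, listed in the same order as DIMENSIONS.
sample = dict(zip(DIMENSIONS, (4, 3, 3, 2, 2, 3, 3, 2, 3)))
total, band, gaps = assess(sample)
print(total, band)  # 25 moderate readiness
print(gaps)
```

Reporting the gaps next to the total matters because a sum can hide a weak spot: strong scores elsewhere can offset a 1 in compliance readiness.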
Your first 90 days: a pilot roadmap
The three steps in this guide fit inside a single quarter. Ninety days gives you enough time to lay the foundation, prove value with real users, and earn the mandate to scale, without compromising the rigor regulated science demands.
Days 1–30: Start and scaffold
Spend the first month on groundwork. None of it produces output yet, but all of it determines whether the next sixty days hold up.
- Convene your steering committee. Confirm the executive sponsor, agree on decision rights, and meet often enough that decisions never hold up the work.
- Pick one or two pilots. Start with the lower-risk, high-value use cases from Step 2, such as scientific documentation or literature review, and define exactly which workflow each pilot lives in.
- Set success metrics before launch. Agree on the adoption, efficiency, quality, and satisfaction measures you'll track weekly, and capture a baseline so improvement is measurable.
- Put guardrails in writing. Document access controls, review requirements, and escalation paths so compliance and quality teams can sign off before the first user logs in.
- Recruit your first users and champions. Choose respected scientists and regulatory specialists, including a few thoughtful skeptics, and give them a direct line to the project team.
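One way to treat the first month as a launch gate is to record each item in a pilot charter and list whatever is still open. The sketch below assumes one baseline per metric category and sign-off from the compliance and quality teams. The class, field names, and sample values are hypothetical.

```python
from dataclasses import dataclass, field

METRICS = ("adoption", "efficiency", "quality", "satisfaction")
GUARDRAILS = ("access controls", "review requirements", "escalation paths")
APPROVERS = ("compliance", "quality")


@dataclass
class PilotCharter:
    """Hypothetical record of the groundwork for one pilot."""
    sponsor: str = ""
    workflow: str = ""
    baselines: dict = field(default_factory=dict)   # metric -> value before launch
    guardrails: set = field(default_factory=set)    # guardrails documented so far
    sign_offs: set = field(default_factory=set)     # teams that have approved
    champions: list = field(default_factory=list)


def launch_blockers(charter):
    """Return every open item; an empty list means the gate is clear."""
    blockers = []
    if not charter.sponsor:
        blockers.append("confirm executive sponsor")
    if not charter.workflow:
        blockers.append("define the pilot workflow")
    # Assumption: one baseline value per metric category is enough.
    blockers += [f"baseline: {m}" for m in METRICS if m not in charter.baselines]
    blockers += [f"document: {g}" for g in GUARDRAILS if g not in charter.guardrails]
    blockers += [f"sign-off: {t}" for t in APPROVERS if t not in charter.sign_offs]
    if not charter.champions:
        blockers.append("recruit first users and champions")
    return blockers


# Illustrative charter with two items still open.
charter = PilotCharter(
    sponsor="head of R&D",
    workflow="literature review",
    baselines={"adoption": 0, "efficiency": 20, "quality": 4},
    guardrails=set(GUARDRAILS),
    sign_offs={"compliance"},
    champions=["scientist A", "regulatory specialist B"],
)
print(launch_blockers(charter))  # ['baseline: satisfaction', 'sign-off: quality']
```

The baseline check tests for presence rather than a nonzero value, since adoption usually starts at zero before launch.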
Days 31–60: Prove
With scaffolding in place, move the pilot into real work and let the evidence accumulate.
- Go live in real workflows. Run the pilot inside actual studies and submissions rather than sandboxes, with human review on every output.
- Track metrics weekly. Review adoption, efficiency, quality, and satisfaction numbers as they come in so you catch friction while there's still time to fix it.
- Hold structured feedback sessions. Capture what users work around, what surprises them, and what they'd miss most if the tool disappeared tomorrow.
- Build the validation record as you go. Collect audit trails, review evidence, and change documentation now rather than reconstructing it later.
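To show what collecting review evidence as you go might look like, here is a minimal sketch that logs each human review with a timestamp. It uses a SHA-256 hash chain, a technique chosen here for illustration, so that later edits to an entry become detectable. The function and field names are hypothetical, and the sketch is an illustration rather than a validated 21 CFR Part 11 system.

```python
import hashlib
import json
from datetime import datetime, timezone


def digest(body):
    """Hash a JSON-serializable dict with a stable key order."""
    payload = json.dumps(body, sort_keys=True).encode("utf-8")
    return hashlib.sha256(payload).hexdigest()


def record_review(log, output_id, reviewer, decision):
    """Append one human review, linked to the previous entry's hash."""
    body = {
        # Assumption: these fields stand in for whatever your quality team requires.
        "output_id": output_id,
        "reviewer": reviewer,
        "decision": decision,
        "timestamp": datetime.now(timezone.utc).isoformat(),
        "prev_hash": log[-1]["hash"] if log else "",
    }
    log.append({**body, "hash": digest(body)})


def is_intact(log):
    """Recompute each hash and check that every link points to its predecessor."""
    prev_hash = ""
    for entry in log:
        body = {k: v for k, v in entry.items() if k != "hash"}
        if body["prev_hash"] != prev_hash or digest(body) != entry["hash"]:
            return False
        prev_hash = entry["hash"]
    return True


audit_log = []
record_review(audit_log, "draft-001", "reviewer A", "approved")
record_review(audit_log, "draft-002", "reviewer B", "returned for edits")
print(is_intact(audit_log))  # True

# Changing a past decision on a copy breaks the chain.
tampered = [dict(entry) for entry in audit_log]
tampered[0]["decision"] = "rejected"
print(is_intact(tampered))  # False
```

The chain alone cannot detect entries removed from the end or a full rewrite of every hash, so it would still depend on access controls and protected storage.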
Days 61–90: Scale
The final month converts pilot results into an expansion mandate.
- Run the post-mortem. Look past the headline numbers to the workarounds, surprises, and adoption patterns described in Step 2.
- Take results to the steering committee. Present metrics against the baselines you set in month one, and secure budget and sponsorship for the next wave.
- Stand up your center of excellence. Seed it with pilot champions and the validation practices you've already proven, so the second wave starts faster than the first.
- Choose the next use cases. Let cross-functional demand from your showcases guide the queue, and sunset anything that didn't earn its place.
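Presenting results against month-one baselines is easier when every metric sits on the same scale. This sketch assumes each metric was also given a target before launch and reports progress as (current - baseline) / (target - baseline). The decision rule, function names, units, and numbers are all hypothetical placeholders for whatever your steering committee agrees on.

```python
def progress(baseline, target, current):
    """Fraction of the baseline-to-target gap closed (1.0 means target met)."""
    if target == baseline:
        raise ValueError("target must differ from baseline")
    # Works in both directions: for lower-is-better metrics the signs cancel.
    return (current - baseline) / (target - baseline)


def recommend(metrics):
    """Hypothetical rule mapping pilot results to scale, iterate, or sunset."""
    scores = {name: progress(*values) for name, values in metrics.items()}
    met = sum(1 for score in scores.values() if score >= 1.0)
    # Assumption: a quality regression, or no targets met, ends the pilot.
    if scores["quality"] < 0 or met == 0:
        return "sunset", scores
    if met == len(scores):
        return "scale", scores
    return "iterate", scores


# Made-up values as (baseline, target, current).
results = {
    "adoption": (0, 60, 66),          # percent of invited users active weekly
    "efficiency": (20, 15, 14),       # hours per draft, lower is better
    "quality": (4, 3, 3),             # review findings per draft, lower is better
    "satisfaction": (3.0, 4.0, 3.5),  # survey score out of 5
}

decision, scores = recommend(results)
print(decision)  # iterate
for name, score in scores.items():
    print(f"{name}: {score:.0%} of target")
```

Measuring against the gap to target also avoids dividing by a zero baseline, which a plain percent-change formula would do for adoption. A rule like this informs the discussion, but the workarounds and surprises from the post-mortem belong beside it.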